---
name: view-pdf
description: Interactive PDF viewer. Use when the user wants to open, show, or view a PDF and collaborate on it visually — annotate, highlight, stamp, fill form fields, place signature/initials, or review markup together. Not for summarization or text extraction (use native Read instead).
---

# PDF Viewer — Interactive Document Workflows

You have access to a local PDF server that renders documents in a live
viewer and lets you annotate, fill forms, and place signatures with
real-time visual feedback.

## When to use this skill

**Use the PDF viewer when the user wants interactivity:**
- "Show me this contract" / "Open this paper"
- "Highlight the key terms and let me review"
- "Help me fill out this form"
- "Sign this on page 3" / "Add my initials to each page"
- "Stamp this CONFIDENTIAL" / "Mark this as approved"
- "Walk me through this document and annotate the important parts"

**Do NOT use the viewer for pure ingestion:**
- "Summarize this PDF" → use the native Read tool directly
- "What does page 5 say?" → use Read
- "Extract the table from section 3" → use Read

The viewer's value lies in showing the user the document and
collaborating on markup, not in streaming text back to you.

## Tools

### `list_pdfs`
List available local PDFs and allowed local directories. No arguments.

### `display_pdf`
Open a PDF in the interactive viewer. **Call once per document.**
- `url`: local file path or HTTPS URL
- `page`: initial page (optional, default 1)
- `elicit_form_inputs`: if `true`, prompts the user to fill in form
  fields before the document is displayed (use for interactive
  form filling)

Returns a `viewUUID`; pass it to every `interact` call. Calling
`display_pdf` again creates a **separate** viewer, and `interact` calls
that use the new UUID won't reach the viewer the user is looking at.

Also returns `formFields` (name, type, page, bounding box) if the PDF
has fillable fields. Use these bounding boxes to place signatures.
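
A minimal sketch of the call-once rule, assuming a hypothetical
`call_tool(name, args)` function that invokes a tool and returns its
result as a dict. `ViewerSessions`, the stub, and the file name are
illustrative only.

```python
class ViewerSessions:
    """Hypothetical helper: open each document once and reuse its viewer."""

    def __init__(self, call_tool):
        self._call_tool = call_tool  # assumption: callable(name, args) -> dict
        self._views = {}             # url -> cached display_pdf result

    def open(self, url, page=1):
        # Only the first request for a URL calls display_pdf.
        if url not in self._views:
            args = {"url": url, "page": page}
            self._views[url] = self._call_tool("display_pdf", args)
        return self._views[url]


calls = []


def fake_call_tool(name, args):
    """Stub standing in for the real server; records every call."""
    calls.append((name, args))
    return {"viewUUID": f"view-{len(calls)}", "formFields": []}


sessions = ViewerSessions(fake_call_tool)
first = sessions.open("contract.pdf")
second = sessions.open("contract.pdf")
print(first["viewUUID"] == second["viewUUID"])  # True
```

To change pages in an open viewer, send `navigate` through `interact`
rather than reopening the document.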

### `interact`
Handles all follow-up actions after `display_pdf`. Pass `viewUUID` plus
one or more commands. **Batch multiple commands in one call** via the
`commands` array; they run sequentially. End each batch with
`get_screenshot` to verify the changes visually.
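
A minimal sketch of building a batch that always ends with a screenshot.
`build_batch` is a hypothetical helper.

```python
def build_batch(view_uuid, commands, page):
    """Hypothetical helper: build arguments for one interact call."""
    batch = list(commands)  # copy so the caller's list is not modified
    # Each command names its operation under an "action" key.
    if not batch or batch[-1]["action"] != "get_screenshot":
        batch.append({"action": "get_screenshot", "page": page})
    return {"viewUUID": view_uuid, "commands": batch}


args = build_batch(
    "example-view-uuid",  # placeholder for the value from display_pdf
    [
        {"action": "navigate", "page": 3},
        {"action": "highlight_text", "query": "termination"},
    ],
    page=3,
)
print([c["action"] for c in args["commands"]])
# ['navigate', 'highlight_text', 'get_screenshot']
```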

**Annotation actions:**
- `add_annotations`: add markup (see Annotation Types below)
- `update_annotations`: modify existing annotations (`id` and `type`
  are required)
- `remove_annotations`: delete annotations, given an array of ids
- `highlight_text`: find text by query and highlight it automatically
  (preferred over manual `rects` for text markup)
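
A minimal sketch of one annotation's lifecycle: add, then update.
`update_command` is a hypothetical helper that enforces the `id` plus
`type` requirement.

```python
def update_command(changes):
    """Hypothetical helper: build an update, requiring id and type on each entry."""
    for change in changes:
        missing = {"id", "type"} - change.keys()
        if missing:
            raise ValueError(f"update is missing {sorted(missing)}")
    return {"action": "update_annotations", "annotations": changes}


note = {"id": "note-1", "type": "note", "page": 2,
        "x": 500, "y": 120, "content": "Check this date"}

commands = [
    {"action": "add_annotations", "annotations": [note]},
    # The stable id is what lets later commands target the same note.
    update_command([{"id": "note-1", "type": "note", "content": "Date confirmed"}]),
]
```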

**Navigation actions:**
- `navigate` (page)
- `search` (query)
- `find` (query, silent)
- `search_navigate` (matchIndex)
- `zoom` (scale 0.5–3.0)
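
A minimal sketch of searching, jumping to a match, and zooming within
the allowed range. `zoom_command` is a hypothetical helper.

```python
MIN_ZOOM, MAX_ZOOM = 0.5, 3.0


def zoom_command(scale):
    """Hypothetical helper: clamp the requested scale to the supported range."""
    return {"action": "zoom", "scale": max(MIN_ZOOM, min(MAX_ZOOM, scale))}


commands = [
    {"action": "search", "query": "indemnification"},
    {"action": "search_navigate", "matchIndex": 1},
    zoom_command(4.0),  # above the maximum, so it is clamped
]
print(commands[-1]["scale"])  # 3.0
```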

**Extraction actions:**
- `get_text`: extract text from page ranges (max 20 pages). Use it to
  read content and decide what to annotate, NOT for summarization.
- `get_screenshot`: capture a page as an image to verify your annotations
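
A minimal sketch of splitting a long span into ranges that respect the
20-page limit, assuming the limit applies per `get_text` request.
`page_ranges` is a hypothetical helper.

```python
def page_ranges(first, last, limit=20):
    """Hypothetical helper: split an inclusive page span into chunks of <= limit pages."""
    # Assumption: the 20-page cap applies to each get_text request.
    return [(start, min(start + limit - 1, last))
            for start in range(first, last + 1, limit)]


print(page_ranges(1, 45))  # [(1, 20), (21, 40), (41, 45)]
```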

**Form action:**
- `fill_form`: fill named fields with `fields: [{name, value}, ...]`
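
A minimal sketch of turning collected answers into the `fields` array,
rejecting names the PDF does not define. The field names and the
`fill_command` helper are hypothetical.

```python
def fill_command(values, form_fields):
    """Hypothetical helper: build a fill_form command from a name -> value dict."""
    known = {field["name"] for field in form_fields}
    unknown = values.keys() - known
    if unknown:
        # Catch typos before the command is sent.
        raise KeyError(f"no such form fields: {sorted(unknown)}")
    fields = [{"name": name, "value": value} for name, value in values.items()]
    return {"action": "fill_form", "fields": fields}


form_fields = [{"name": "full_name"}, {"name": "date"}]  # hypothetical names
command = fill_command({"full_name": "Jane Doe"}, form_fields)
```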

## Annotation Types

All annotations need `id` (a unique string), `type`, and `page`
(1-indexed). Coordinates are in PDF points (1/72 inch) with the origin
at the **top-left** and Y increasing downward, unlike default PDF user
space, whose origin is bottom-left. US Letter is 612×792 pt.
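
A minimal sketch of two common conversions: inches to points, and a box
measured from a bottom-left origin to this top-left system. It assumes
an unrotated US Letter page; both helper names are hypothetical.

```python
POINTS_PER_INCH = 72
LETTER_HEIGHT = 792  # assumption: unrotated US Letter page


def inches_to_points(inches):
    """Hypothetical helper: convert inches to PDF points."""
    return inches * POINTS_PER_INCH


def to_top_left_y(bottom_y, height, page_height=LETTER_HEIGHT):
    """Hypothetical helper: top edge of a box, measured down from the page top."""
    # The box's top edge sits at bottom_y + height above the page bottom.
    return page_height - (bottom_y + height)


# A half-inch-tall box whose bottom edge is one inch above the page bottom.
y = to_top_left_y(inches_to_points(1), inches_to_points(0.5))
print(y)  # 684.0
```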

| Type | Key properties | Use for |
|------|----------------|---------|
| `highlight` | `rects`, `color?`, `content?` | Mark important text |
| `underline` | `rects`, `color?` | Emphasize terms |
| `strikethrough` | `rects`, `color?` | Mark deletions |
| `note` | `x`, `y`, `content`, `color?` | Sticky-note comments |
| `freetext` | `x`, `y`, `content`, `fontSize?` | Visible text on page |
| `rectangle` | `x`, `y`, `width`, `height`, `color?`, `fillColor?` | Box regions |
| `circle` | `x`, `y`, `width`, `height`, `color?`, `fillColor?` | Circle regions |
| `line` | `x1`, `y1`, `x2`, `y2`, `color?` | Draw lines/arrows |
| `stamp` | `x`, `y`, `label`, `color?`, `rotation?` | APPROVED, DRAFT, CONFIDENTIAL, etc. |
| `image` | `imageUrl`, `x?`, `y?`, `width?`, `height?` | **Signatures, initials**, logos |
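
A minimal sketch of checking annotations against the table before
sending them, assuming properties without a `?` are required.
`missing_keys` is a hypothetical helper, not server-side validation.

```python
COMMON = {"id", "type", "page"}

# Assumption: properties without "?" in the table are required.
REQUIRED = {
    "highlight": {"rects"},
    "underline": {"rects"},
    "strikethrough": {"rects"},
    "note": {"x", "y", "content"},
    "freetext": {"x", "y", "content"},
    "rectangle": {"x", "y", "width", "height"},
    "circle": {"x", "y", "width", "height"},
    "line": {"x1", "y1", "x2", "y2"},
    "stamp": {"x", "y", "label"},
    "image": {"imageUrl"},
}


def missing_keys(annotation):
    """Hypothetical helper: sorted list of required keys the annotation lacks."""
    kind = annotation.get("type")
    if kind not in REQUIRED:
        raise ValueError(f"unknown annotation type: {kind!r}")
    return sorted((COMMON | REQUIRED[kind]) - annotation.keys())


stamp = {"id": "stamp-1", "type": "stamp", "page": 1,
         "x": 400, "y": 60, "label": "CONFIDENTIAL"}
print(missing_keys(stamp))  # []
```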

**Image annotations** accept a local file path or HTTPS URL (no `data:`
URIs). Dimensions are auto-detected if omitted. Users can also drag and
drop images directly onto the viewer.
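
A minimal sketch of building an image annotation under these rules.
`image_annotation` and the file path are hypothetical; unset properties
are left out so that auto-detection can apply.

```python
def image_annotation(ann_id, page, source, x=None, y=None, width=None, height=None):
    """Hypothetical helper: build an image annotation from a path or HTTPS URL."""
    lowered = source.lower()
    if lowered.startswith("data:"):
        raise ValueError("data: URIs are not accepted")
    if "://" in lowered and not lowered.startswith("https://"):
        raise ValueError("remote images must use HTTPS")
    annotation = {"id": ann_id, "type": "image", "page": page, "imageUrl": source}
    optional = {"x": x, "y": y, "width": width, "height": height}
    # Omit unset values instead of sending None.
    annotation.update({k: v for k, v in optional.items() if v is not None})
    return annotation


logo = image_annotation("logo-1", 1, "assets/logo.png", x=36, y=36)  # hypothetical path
```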

## Interactive Workflows

### Collaborative annotation (AI-driven)
1. `display_pdf` to open the document
2. `interact` → `get_text` on the relevant page range to understand the
   content
3. Propose a batch of annotations to the user (describe what you'll mark)
4. On approval, `interact` → `add_annotations` + `get_screenshot`
5. Show the user the result, ask for edits, and iterate
6. When done, remind them that they can download the annotated PDF from
   the viewer toolbar

### Form filling (visual, not programmatic)
Unlike headless form tools, this gives the user **live visual
feedback** and handles forms with cryptic or unnamed fields, where the
label is printed on the page rather than stored in field metadata.

1. `display_pdf`, then inspect the returned `formFields` (name, type,
   page, bounding box)
2. If field names are cryptic (`Text1`, `Field_7`), call
   `get_screenshot` on those pages and match bounding boxes to the
   visual labels
3. Ask the user for values using the **visual** labels, or infer them
   from context
4. `interact` → `fill_form`, then `get_screenshot` to show the result
5. The user confirms or edits directly in the viewer

For simple, well-labeled forms, call `display_pdf` with
`elicit_form_inputs: true` to prompt the user up front instead.
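
A minimal sketch of finding the pages that need a screenshot because
their field names are cryptic. The regular expression is an assumed
heuristic generalized from `Text1` and `Field_7`; the helper and the
sample fields are hypothetical.

```python
import re

# Assumption: "Text" or "Field" followed by digits signals an auto-generated name.
CRYPTIC = re.compile(r"(text|field)_?\d+", re.IGNORECASE)


def pages_to_screenshot(form_fields):
    """Hypothetical helper: sorted pages holding cryptic or unnamed fields."""
    return sorted({
        field["page"] for field in form_fields
        if not field["name"] or CRYPTIC.fullmatch(field["name"])
    })


fields = [  # hypothetical formFields entries, trimmed to name and page
    {"name": "full_name", "page": 1},
    {"name": "Text1", "page": 2},
    {"name": "Field_7", "page": 3},
]
print(pages_to_screenshot(fields))  # [2, 3]
```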

### Signing (visual, not certified)
1. Ask for the path to the signature or initials image
2. `display_pdf`, then check `formFields` for signature-type fields; if
   there are none, ask for the page and position
3. `interact` → `add_annotations` with `type: "image"` at the target
   coordinates
4. `get_screenshot` to confirm placement
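
Step 3 can be sketched as fitting the image inside a signature field
without distorting it. The helper takes the target box in top-left PDF
points and the image size as its own arguments; the helper and sample
values are hypothetical.

```python
def place_signature(field, box, image_path, image_width, image_height):
    """Hypothetical helper: center the image in the field, keeping its aspect ratio."""
    box_x, box_y, box_width, box_height = box  # target box in top-left PDF points
    scale = min(box_width / image_width, box_height / image_height)
    width, height = image_width * scale, image_height * scale
    return {
        "id": f"sig-{field['name']}",
        "type": "image",
        "page": field["page"],
        "imageUrl": image_path,
        "x": box_x + (box_width - width) / 2,
        "y": box_y + (box_height - height) / 2,
        "width": width,
        "height": height,
    }


field = {"name": "signature", "page": 3}
signature = place_signature(field, (72, 650, 200, 50), "signature.png", 400, 200)
print(signature["x"], signature["width"])  # 122.0 100.0
```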

**Disclaimer:** This places a visual signature image. It is **not** a
certified or cryptographic digital signature.

## Supported Sources

- Local files (paths under client MCP roots)
- arXiv (`/abs/` URLs auto-convert to PDF)
- Any direct HTTPS PDF URL (bioRxiv, Zenodo, OSF, etc.); use the
  direct PDF link, not the landing page
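
A minimal sketch of a pre-check that sorts a source into these
categories. `classify_source` and the root directory are hypothetical,
and the server's own checks may differ.

```python
from pathlib import Path
from urllib.parse import urlparse


def classify_source(source, roots):
    """Hypothetical helper: return 'arxiv', 'https', 'local', or 'unsupported'."""
    parsed = urlparse(source)
    if parsed.scheme == "https":
        if parsed.hostname == "arxiv.org" and parsed.path.startswith("/abs/"):
            return "arxiv"
        return "https"  # cannot tell a direct PDF link from a landing page
    if "://" in source:
        return "unsupported"
    # Resolve first so ".." segments cannot escape an allowed root.
    path = Path(source).resolve()
    if any(Path(root).resolve() in path.parents for root in roots):
        return "local"
    return "unsupported"


roots = ["/srv/docs"]  # hypothetical MCP root
print(classify_source("/srv/docs/contract.pdf", roots))  # local
```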

## Out of Scope

- **Summarization / text extraction** — use native Read instead
- **Certified digital signatures** — image stamping only
- **PDF creation** — this works on existing PDFs only
